# Telegram — Access & Delivery

A Telegram bot is publicly addressable. Anyone who finds its username can DM it, and without a gate those messages would flow straight into your assistant session. The access model described here decides who gets through.

By default, a DM from an unknown sender triggers **pairing**: the bot replies with a 6-character code and drops the message. Run `/telegram:access pair <code>` from your assistant session to approve the sender. Once approved, their subsequent messages pass through.
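
A minimal sketch of that handshake, not the plugin's actual code. The function names are hypothetical; the `pending` key and the fields of its entries follow the state shape of `access.json`.

```python
import secrets
import time


def request_pairing(access: dict, sender_id: str, chat_id: str, ttl_ms: int) -> str:
    """Return the code to reply with. The inbound message itself is dropped."""
    # Pending codes live under the "pending" key.
    pending = access.setdefault("pending", {})
    # 3 random bytes give a 6-character code like a4f91c.
    code = secrets.token_hex(3)
    while code in pending:
        code = secrets.token_hex(3)
    now = int(time.time() * 1000)
    pending[code] = {
        "senderId": sender_id,
        "chatId": chat_id,
        "createdAt": now,
        "expiresAt": now + ttl_ms,
    }
    return code


def approve_pairing(access: dict, code: str) -> bool:
    """Move the sender behind `code` into allowFrom; False if the code is unknown."""
    entry = access.get("pending", {}).pop(code, None)
    if entry is None:
        return False
    sender_id = entry["senderId"]
    allow_from = access.setdefault("allowFrom", [])
    if sender_id not in allow_from:
        allow_from.append(sender_id)
    return True


access = {"dmPolicy": "pairing", "allowFrom": []}
code = request_pairing(access, "412587349", "412587349", ttl_ms=60_000)
approve_pairing(access, code)
print(access["allowFrom"])  # ['412587349']
```

In this sketch, approval removes the code from `pending`, so each code works only once.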

All state lives in `~/.claude/channels/telegram/access.json`. The `/telegram:access` skill commands edit this file; the server re-reads it on every inbound message, so changes take effect without a restart. Set `TELEGRAM_ACCESS_MODE=static` to pin config to what was on disk at boot (pairing is unavailable in static mode since it requires runtime writes).
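
One difference between the two modes is when the file is read. A rough sketch, with hypothetical helper names (`read_access`, `make_loader`); the path, the environment variable, and the missing-file default come from the plugin's docs.

```python
import json
import os
import tempfile
from pathlib import Path

ACCESS_PATH = Path("~/.claude/channels/telegram/access.json")


def read_access(path: Path) -> dict:
    """Parse the config; a missing file means pairing with empty lists."""
    try:
        return json.loads(path.expanduser().read_text(encoding="utf-8"))
    except FileNotFoundError:
        return {"dmPolicy": "pairing", "allowFrom": [], "groups": {}, "pending": {}}


def make_loader(path: Path = ACCESS_PATH, env=os.environ):
    """Hypothetical helper: returns a function to call per inbound message."""
    if env.get("TELEGRAM_ACCESS_MODE") == "static":
        snapshot = read_access(path)  # read once, at boot
        return lambda: snapshot
    return lambda: read_access(path)  # re-read on every call


# Demo in a temp directory: both loaders start before the file is edited.
with tempfile.TemporaryDirectory() as tmp:
    path = Path(tmp) / "access.json"
    path.write_text('{"dmPolicy": "allowlist"}', encoding="utf-8")
    live = make_loader(path, env={})
    pinned = make_loader(path, env={"TELEGRAM_ACCESS_MODE": "static"})
    path.write_text('{"dmPolicy": "disabled"}', encoding="utf-8")
    policies = (live()["dmPolicy"], pinned()["dmPolicy"])

print(policies)  # ('disabled', 'allowlist')
```

The live loader picks up the edit; the static one keeps its boot-time snapshot.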

## At a glance

| Item | Value |
| --- | --- |
| Default policy | `pairing` |
| Sender ID | Numeric user ID (e.g. `412587349`) |
| Group key | Supergroup ID (negative, `-100…` prefix) |
| `ackReaction` quirk | Fixed whitelist only; non-whitelisted emoji silently do nothing |
| Config file | `~/.claude/channels/telegram/access.json` |

## DM policies

`dmPolicy` controls how DMs from senders not on the allowlist are handled. The exception is `disabled`, which applies to all senders.

| Policy | Behavior |
| --- | --- |
| `pairing` (default) | Reply with a pairing code, drop the message. Approve with `/telegram:access pair <code>`. |
| `allowlist` | Drop silently. No reply. Useful if the bot's username is guessable and pairing replies would attract spam. |
| `disabled` | Drop everything, including allowlisted users and groups. |

```
/telegram:access policy allowlist
```
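
The policy table can be read as a short decision function. This is a sketch of the documented behavior; `gate_dm` and its return values (`deliver`, `pair`, `drop`) are hypothetical names.

```python
def gate_dm(access: dict, sender_id: str) -> str:
    """Hypothetical gate: returns "deliver", "pair", or "drop" for a DM."""
    policy = access.get("dmPolicy", "pairing")
    # Checked first: disabled overrides the allowlist.
    if policy == "disabled":
        return "drop"
    if sender_id in access.get("allowFrom", []):
        return "deliver"
    # Unknown sender: pairing replies with a code, allowlist stays silent.
    return "pair" if policy == "pairing" else "drop"


access = {"dmPolicy": "allowlist", "allowFrom": ["412587349"]}
print(gate_dm(access, "412587349"))  # deliver
print(gate_dm(access, "628194073"))  # drop
```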

## User IDs

Telegram identifies users by **numeric IDs** like `412587349`. Usernames are optional and mutable; numeric IDs are permanent. The allowlist stores numeric IDs.

Pairing captures the ID automatically. To find one manually, have the person message [@userinfobot](https://t.me/userinfobot), which replies with their ID. Forwarding any of their messages to @userinfobot also works.

```
/telegram:access allow 412587349
/telegram:access remove 412587349
```
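
One detail matters if you script against the file: `allowFrom` holds IDs as strings, while the Bot API reports `from.id` as an integer. A small sketch with hypothetical helpers.

```python
def allow(access: dict, user_id: str) -> None:
    """Hypothetical equivalent of `allow`: add a numeric ID once."""
    allow_from = access.setdefault("allowFrom", [])
    if user_id not in allow_from:
        allow_from.append(user_id)


def is_allowed(access: dict, message: dict) -> bool:
    """Compare as strings: the integer from.id would never match otherwise."""
    return str(message["from"]["id"]) in access.get("allowFrom", [])


access = {}
allow(access, "412587349")
print(is_allowed(access, {"from": {"id": 412587349}}))  # True
```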

## Groups

Groups are off by default. Opt each one in individually.

```
/telegram:access group add -1001654782309
```

Supergroup IDs are negative numbers with a `-100` prefix, e.g. `-1001654782309`. They're not shown in the Telegram UI. To find one, either add [@RawDataBot](https://t.me/RawDataBot) to the group temporarily (it dumps a JSON blob that includes the chat ID), or add your bot and run `/telegram:access` to see groups whose messages were recently dropped.
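
To pull the ID out of such a dump, something like the following should work, assuming the blob follows the Bot API update shape (`message.chat.id`). The `supergroup_key` helper and the trimmed sample dump are hypothetical.

```python
import json


def supergroup_key(dump: str) -> str:
    """Return the chat ID as the string key used under `groups`."""
    # Assumption: the dump is a Bot API update with a message.chat object.
    chat = json.loads(dump)["message"]["chat"]
    key = str(chat["id"])
    if not key.startswith("-100"):
        raise ValueError(f"{key} does not have the -100 supergroup prefix")
    return key


# Hypothetical, trimmed sample; a real dump contains many more fields.
dump = '{"message": {"chat": {"id": -1001654782309, "type": "supergroup"}}}'
print(supergroup_key(dump))  # -1001654782309
```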

With the default `requireMention: true`, the bot responds only when it is @mentioned, replied to, or matched by a `mentionPatterns` regex. Pass `--no-mention` to process every message, or `--allow id1,id2` to restrict which members can trigger it.

```
/telegram:access group add -1001654782309 --no-mention
/telegram:access group add -1001654782309 --allow 412587349,628194073
/telegram:access group rm -1001654782309
```
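
These options combine roughly as in the sketch below. `gate_group` is a hypothetical name, the order of the checks is an assumption, and `mentioned` stands in for the result of mention detection.

```python
def gate_group(access: dict, chat_id: int, sender_id: int, mentioned: bool) -> bool:
    """Hypothetical gate: True if a group message should be delivered."""
    # dmPolicy "disabled" drops group traffic too.
    if access.get("dmPolicy") == "disabled":
        return False
    group = access.get("groups", {}).get(str(chat_id))
    if group is None:
        return False  # groups are off until opted in
    # An empty per-group allowFrom means any member may trigger the bot.
    members = group.get("allowFrom", [])
    if members and str(sender_id) not in members:
        return False
    return mentioned or not group.get("requireMention", True)


access = {
    "groups": {
        "-1001654782309": {"requireMention": True, "allowFrom": ["412587349"]},
    },
}
print(gate_group(access, -1001654782309, 412587349, mentioned=True))  # True
print(gate_group(access, -1001654782309, 628194073, mentioned=True))  # False
```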

**Privacy mode.** Telegram bots default to a server-side privacy mode that filters group messages before they reach your code: only @mentions and replies are delivered. This matches the default `requireMention: true`, so it's normally invisible. Using `--no-mention` requires disabling privacy mode as well: message [@BotFather](https://t.me/BotFather), send `/setprivacy`, pick your bot, choose **Disable**. Without that step, Telegram never delivers the messages regardless of local config.
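
You can spot this mismatch from the Bot API's `getMe` result, whose `can_read_all_group_messages` field is true when privacy mode is disabled. A sketch, assuming you have already fetched that result as `me`; the helper name is hypothetical and it ignores per-group admin status.

```python
def groups_blocked_by_privacy(access: dict, me: dict) -> list[str]:
    """Hypothetical check: --no-mention groups that privacy mode still filters."""
    # Assumption: `me` is the "result" object of a getMe response.
    if me.get("can_read_all_group_messages"):
        return []  # privacy mode is off, so nothing is filtered
    return [
        chat_id
        for chat_id, group in access.get("groups", {}).items()
        if not group.get("requireMention", True)
    ]


access = {"groups": {"-1001654782309": {"requireMention": False}}}
me = {"can_read_all_group_messages": False}
print(groups_blocked_by_privacy(access, me))  # ['-1001654782309']
```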

## Mention detection

In groups with `requireMention: true`, any of the following triggers the bot:

- A structured `@botusername` mention
- A reply to one of the bot's messages
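- A case-insensitive match against any regex in `mentionPatterns` (only on messages Telegram delivers, so plain-text patterns need privacy mode disabled)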

```
/telegram:access set mentionPatterns '["^hey claude\\b", "\\bassistant\\b"]'
```
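
The three triggers can be sketched against Bot API message fields (`text`, `entities`, `reply_to_message`). The function names, `example_bot`, and the bot ID are hypothetical, captions are ignored, and Python's `re` stands in for whichever regex engine the server uses.

```python
import re


def entity_text(text: str, entity: dict) -> str:
    """Slice out an entity; Telegram offsets are in UTF-16 code units."""
    raw = text.encode("utf-16-le")
    start = entity["offset"] * 2
    return raw[start:start + entity["length"] * 2].decode("utf-16-le")


def is_mentioned(message: dict, bot_id: int, bot_username: str, patterns: list[str]) -> bool:
    """Hypothetical check covering the three documented triggers."""
    text = message.get("text", "")
    # 1. Structured @botusername mention (usernames are case-insensitive).
    for entity in message.get("entities", []):
        if entity["type"] == "mention":
            if entity_text(text, entity).lower() == f"@{bot_username}".lower():
                return True
    # 2. Reply to one of the bot's own messages.
    replied_to = message.get("reply_to_message", {})
    if replied_to.get("from", {}).get("id") == bot_id:
        return True
    # 3. Any mentionPatterns regex, matched case-insensitively.
    return any(re.search(p, text, re.IGNORECASE) for p in patterns)


patterns = [r"^hey claude\b", r"\bassistant\b"]
# Hypothetical bot identity: ID 1, username "example_bot".
print(is_mentioned({"text": "Hey Claude, status?"}, 1, "example_bot", patterns))  # True
print(is_mentioned({"text": "assistants everywhere"}, 1, "example_bot", patterns))  # False
```

The doubled backslashes in the `set` command are JSON escaping: `\\b` in JSON becomes the regex word boundary `\b`.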

## Delivery

Configure outbound behavior with `/telegram:access set <key> <value>`.

**`ackReaction`** sets the emoji the bot reacts with when an inbound message arrives; an empty string disables it. Telegram accepts only a **fixed whitelist** of reaction emoji; anything else is silently ignored. The full Bot API list:

> 👍 👎 ❤ 🔥 🥰 👏 😁 🤔 🤯 😱 🤬 😢 🎉 🤩 🤮 💩 🙏 👌 🕊 🤡 🥱 🥴 😍 🐳 ❤‍🔥 🌚 🌭 💯 🤣 ⚡ 🍌 🏆 💔 🤨 😐 🍓 🍾 💋 🖕 😈 😴 😭 🤓 👻 👨‍💻 👀 🎃 🙈 😇 😨 🤝 ✍ 🤗 🫡 🎅 🎄 ☃ 💅 🤪 🗿 🆒 💘 🙉 🦄 😘 💊 🙊 😎 👾 🤷‍♂ 🤷 🤷‍♀ 😡

```
/telegram:access set ackReaction 👀
/telegram:access set ackReaction ""
```
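
Since an unsupported emoji gives no feedback, it can help to check the value before using it. A sketch that builds a Bot API `setMessageReaction` payload; `ack_payload` is hypothetical, the set is only a subset of the list above, and raising an error is this example's choice rather than the plugin's behavior.

```python
from typing import Optional

# Subset of the whitelist, for brevity.
ALLOWED_REACTIONS = {"👍", "👎", "🔥", "🎉", "👀"}


def ack_payload(chat_id: int, message_id: int, emoji: str) -> Optional[dict]:
    """Hypothetical helper: setMessageReaction body, or None when disabled."""
    if emoji == "":
        return None  # empty string turns the reaction off
    # Assumption: fail loudly here instead of letting it be ignored.
    if emoji not in ALLOWED_REACTIONS:
        raise ValueError(f"{emoji!r} is not in the reaction whitelist")
    return {
        "chat_id": chat_id,
        "message_id": message_id,
        "reaction": [{"type": "emoji", "emoji": emoji}],
    }


payload = ack_payload(412587349, 42, "👀")
```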

**`replyToMode`** controls threading on chunked replies. When a long response is split, `first` (default) threads only the first chunk under the inbound message; `all` threads every chunk; `off` sends all chunks standalone.
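
In the Bot API, a `sendMessage` call replies to a message through `reply_parameters`. A sketch of the three modes, with a hypothetical `build_messages` helper:

```python
def build_messages(chat_id: int, inbound_id: int, chunks: list[str], mode: str = "first") -> list[dict]:
    """Hypothetical helper: one sendMessage body per chunk."""
    messages = []
    for index, chunk in enumerate(chunks):
        payload = {"chat_id": chat_id, "text": chunk}
        # "all" threads every chunk, "first" only chunk 0, "off" none.
        if mode == "all" or (mode == "first" and index == 0):
            payload["reply_parameters"] = {"message_id": inbound_id}
        messages.append(payload)
    return messages


messages = build_messages(412587349, 42, ["part one", "part two"])
print(["reply_parameters" in m for m in messages])  # [True, False]
```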

**`textChunkLimit`** sets the length at which a response is split. Telegram rejects messages over 4096 characters, so keep it at or below 4096.

**`chunkMode`** chooses the split strategy: `length` cuts exactly at the limit; `newline` prefers paragraph boundaries.
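
A minimal sketch of the two strategies. `split_text` is hypothetical.

```python
def split_text(text: str, limit: int, mode: str) -> list[str]:
    """Hypothetical splitter for chunkMode "length" or "newline"."""
    # Avoid a zero-length cut.
    limit = max(1, limit)
    chunks = []
    while len(text) > limit:
        cut = limit  # hard cut: always for "length", last resort for "newline"
        if mode == "newline":
            paragraph = text.rfind("\n\n", 0, limit)
            if paragraph > 0:
                cut = paragraph
        chunks.append(text[:cut])
        text = text[cut:]
        if mode == "newline":
            text = text.lstrip("\n")  # drop the separator we split on
    if text:
        chunks.append(text)
    return chunks


print(split_text("aaaa\n\nbbbb", 7, "length"))   # ['aaaa\n\nb', 'bbb']
print(split_text("aaaa\n\nbbbb", 7, "newline"))  # ['aaaa', 'bbbb']
```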

## Skill reference

| Command | Effect |
| --- | --- |
| `/telegram:access` | Print current state: policy, allowlist, pending pairings, enabled groups. |
| `/telegram:access pair a4f91c` | Approve pairing code `a4f91c`. Adds the sender to `allowFrom` and sends a confirmation on Telegram. |
| `/telegram:access deny a4f91c` | Discard a pending code. The sender is not notified. |
| `/telegram:access allow 412587349` | Add a user ID directly. |
| `/telegram:access remove 412587349` | Remove from the allowlist. |
| `/telegram:access policy allowlist` | Set `dmPolicy`. Values: `pairing`, `allowlist`, `disabled`. |
| `/telegram:access group add -1001654782309` | Enable a group. Flags: `--no-mention` (also requires disabling privacy mode), `--allow id1,id2`. |
| `/telegram:access group rm -1001654782309` | Disable a group. |
| `/telegram:access set ackReaction 👀` | Set a config key: `ackReaction`, `replyToMode`, `textChunkLimit`, `chunkMode`, `mentionPatterns`. |

## Config file

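The config lives at `~/.claude/channels/telegram/access.json`. A missing file is equivalent to the `pairing` policy with empty lists, so the first DM triggers pairing. The comments below are explanatory; standard JSON doesn't allow them, so leave them out when editing the file by hand.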

```jsonc
{
  // Handling for DMs from senders not in allowFrom.
  "dmPolicy": "pairing",

  // Numeric user IDs allowed to DM.
  "allowFrom": ["412587349"],

  // Groups the bot is active in. Empty object = DM-only.
  "groups": {
    "-1001654782309": {
      // true: respond only to @mentions, replies, and mentionPatterns matches.
      // false also requires disabling privacy mode via BotFather.
      "requireMention": true,
      // Restrict triggers to these senders. Empty = any member (subject to requireMention).
      "allowFrom": []
    }
  },

  // Case-insensitive regexes that count as a mention.
  "mentionPatterns": ["^hey claude\\b"],

  // Emoji from Telegram's fixed whitelist. Empty string disables.
  "ackReaction": "👀",

  // Threading on chunked replies: first | all | off
  "replyToMode": "first",

  // Split threshold. Telegram rejects > 4096.
  "textChunkLimit": 4096,

  // length = cut at limit. newline = prefer paragraph boundaries.
  "chunkMode": "newline"
}
```
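
If you edit the file by hand, a quick sanity check against the values documented here can catch typos before the next message arrives. `lint_access` is a hypothetical helper, not part of the plugin, and Python's `re` may accept slightly different syntax than the server's regex engine.

```python
import re

# Allowed values, as listed on this page.
CHOICES = {
    "dmPolicy": {"pairing", "allowlist", "disabled"},
    "replyToMode": {"first", "all", "off"},
    "chunkMode": {"length", "newline"},
}


def lint_access(access: dict) -> list[str]:
    """Hypothetical linter: returns one message per problem found."""
    problems = []
    for key, valid in CHOICES.items():
        if key in access and access[key] not in valid:
            problems.append(f"{key}: unknown value {access[key]!r}")
    if access.get("textChunkLimit", 4096) > 4096:
        problems.append("textChunkLimit: above Telegram's 4096 limit")
    for user_id in access.get("allowFrom", []):
        if not (isinstance(user_id, str) and user_id.isdigit()):
            problems.append(f"allowFrom: {user_id!r} is not a numeric string")
    for pattern in access.get("mentionPatterns", []):
        try:
            re.compile(pattern)  # assumption: Python syntax is close enough
        except re.error:
            problems.append(f"mentionPatterns: invalid regex {pattern!r}")
    return problems


print(lint_access({"dmPolicy": "open"}))  # ["dmPolicy: unknown value 'open'"]
```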
