# Telegram

Connect a Telegram bot to your Claude Code session through an MCP server.

The MCP server logs into Telegram as a bot and gives Claude tools to reply to, react to, and edit messages. When you message the bot, the server forwards the message to your Claude Code session.

## Prerequisites

- [Bun](https://bun.sh), the runtime the MCP server runs on. Install it with `curl -fsSL https://bun.sh/install | bash`.

## Quick Setup

> Default pairing flow for a single-user DM bot. See [ACCESS.md](./ACCESS.md) for groups and multi-user setups.

**1. Create a bot with BotFather.**

Open a chat with [@BotFather](https://t.me/BotFather) on Telegram and send `/newbot`. BotFather asks for two things:

- **Name**: the display name shown in chat headers. It can be anything and may contain spaces.
- **Username**: a unique handle ending in `bot` (e.g. `my_assistant_bot`). This becomes your bot's link: `t.me/my_assistant_bot`.

BotFather replies with a token that looks like `123456789:AAHfiqksKZ8...` (shortened here). Copy the whole token, including the leading number and colon.
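
To catch a partial copy before going further, you can check the token's shape and then ask Telegram's `getMe` method whether it accepts it. This is a minimal sketch: both helper names are hypothetical, and the character set allowed after the colon is an assumption rather than a documented format.

```sh
# Hypothetical helper: succeeds if the argument looks like <digits>:<secret>.
# Assumption: the secret uses only letters, digits, "_" and "-".
looks_like_bot_token() {
  printf '%s\n' "$1" | grep -Eq '^[0-9]+:[A-Za-z0-9_-]+$'
}

# Hypothetical helper: checks the shape locally, then calls the Bot API's
# getMe method. curl -f exits non-zero if Telegram rejects the token.
verify_bot_token() {
  if ! looks_like_bot_token "$1"; then
    echo "token should look like <digits>:<secret>" >&2
    return 1
  fi
  curl -fsS "https://api.telegram.org/bot$1/getMe"
}
```

Run `verify_bot_token '<your token>'`; a working token should return JSON that includes your bot's username.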

**2. Install the plugin.**

These are Claude Code commands — run `claude` to start a session first.

Install the plugin:
```
/plugin install telegram@claude-plugins-official
```

**3. Give the server the token.**

```
/telegram:configure 123456789:AAHfiqksKZ8...
```

This writes `TELEGRAM_BOT_TOKEN=...` to `~/.claude/channels/telegram/.env`. You can also write that file by hand or set the variable in your shell environment. If both are set, the shell value takes precedence.
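
Writing the file by hand, and the precedence rule, might look like the sketch below. The helper names are hypothetical, `resolve_token` only mirrors the rule described here (it is not the server's own loader), and it assumes `.env` holds plain unquoted `KEY=value` lines.

```sh
# Hypothetical helper: writes the token file. Overwrites any existing .env.
# $1 = token, $2 = optional directory (defaults to the plugin's directory).
write_token_file() {
  dir="${2:-$HOME/.claude/channels/telegram}"
  mkdir -p "$dir"
  # umask covers a newly created file; chmod covers one that already existed.
  (umask 077; printf 'TELEGRAM_BOT_TOKEN=%s\n' "$1" > "$dir/.env")
  chmod 600 "$dir/.env"
}

# Hypothetical helper: prints the shell value if set, else the .env value.
# Assumption: .env holds plain, unquoted KEY=value lines.
resolve_token() {
  dir="${1:-$HOME/.claude/channels/telegram}"
  if [ -n "${TELEGRAM_BOT_TOKEN:-}" ]; then
    printf '%s\n' "$TELEGRAM_BOT_TOKEN"
  else
    sed -n 's/^TELEGRAM_BOT_TOKEN=//p' "$dir/.env"
  fi
}
```

Anyone holding the token can control the bot, which is why the sketch keeps the file readable only by you.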

> To run multiple bots on one machine (different tokens, separate allowlists), point `TELEGRAM_STATE_DIR` at a different directory per instance.

**4. Relaunch with the channel flag.**

The server won't connect without this flag. Exit your session and start a new one:

```sh
claude --channels plugin:telegram@claude-plugins-official
```
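
For the multi-bot setup mentioned in step 3, a small wrapper can pair this command with a per-bot `TELEGRAM_STATE_DIR`. This is a sketch: `run_bot` and the `telegram-<name>` directory naming are hypothetical, and it assumes each instance reads its token from a `.env` inside its own state directory.

```sh
# Hypothetical helper: launches Claude Code for one named bot.
# Assumption: each state directory holds that bot's own .env.
run_bot() {
  (
    # A token exported in the shell would override every instance's .env.
    unset TELEGRAM_BOT_TOKEN
    TELEGRAM_STATE_DIR="$HOME/.claude/channels/telegram-$1"
    export TELEGRAM_STATE_DIR
    mkdir -p "$TELEGRAM_STATE_DIR"
    claude --channels plugin:telegram@claude-plugins-official
  )
}
```

Run `run_bot work` in one terminal and `run_bot personal` in another. The subshell keeps these variable changes out of your interactive shell.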

**5. Pair.**

With Claude Code running from the previous step, DM your bot on Telegram. It replies with a 6-character pairing code. If the bot doesn't respond, make sure your session is running with `--channels`. Then, in your Claude Code session, run:

```
/telegram:access pair <code>
```

Your next DM reaches the assistant.

> Unlike Discord, there's no server invite step: Telegram bots accept DMs immediately. Pairing handles the user-ID lookup, so you never have to touch numeric IDs.

**6. Lock it down.**

Pairing exists to capture user IDs. Once you're paired, switch the policy to `allowlist` so strangers don't get pairing-code replies. Ask Claude to do it, or run `/telegram:access policy allowlist` directly.

## Access control

See **[ACCESS.md](./ACCESS.md)** for DM policies, groups, mention detection, delivery config, skill commands, and the `access.json` schema.

Quick reference: IDs are **numeric user IDs** (get yours from [@userinfobot](https://t.me/userinfobot)). Default policy is `pairing`. `ackReaction` only accepts Telegram's fixed emoji whitelist.

## Tools exposed to the assistant

| Tool | Purpose |
| --- | --- |
| `reply` | Send a message to a chat. Takes `chat_id` + `text`, optionally `reply_to` (message ID) for native threading and `files` (absolute paths) for attachments. Images (`.jpg`/`.png`/`.gif`/`.webp`) are sent as photos with an inline preview; other types are sent as documents. Max 50 MB per file. Long text is split into chunks automatically; files are sent as separate messages after the text. Returns the sent message ID(s). |
| `react` | Add an emoji reaction to a message by ID. **Only Telegram's fixed whitelist** is accepted (👍 👎 ❤ 🔥 👀 etc.). |
| `edit_message` | Edit a message the bot previously sent. Useful for "working…" → result progress updates. Only works on the bot's own messages. |
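
The attachment rules for `reply` can be sketched as a local pre-check that predicts how a file would be sent. `classify_attachment` is a hypothetical helper, not the server's code; it does not check the 50MB limit.

```sh
# Hypothetical helper: prints "photo" or "document", or fails with a reason.
classify_attachment() {
  case "$1" in
    /*) ;;
    *) echo "path must be absolute: $1" >&2; return 1 ;;
  esac
  if [ ! -f "$1" ]; then
    echo "no such file: $1" >&2
    return 1
  fi
  case "$1" in
    *.jpg|*.png|*.gif|*.webp) echo photo ;;
    *) echo document ;;
  esac
}
```

Under these rules, a small `/tmp/chart.png` classifies as `photo` and a small `/tmp/report.pdf` as `document`.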

Inbound messages automatically trigger a typing indicator: Telegram shows
"botname is typing…" while the assistant works on a response.

## Photos

Inbound photos are downloaded to `~/.claude/channels/telegram/inbox/` and the
local path is included in the `<channel>` notification so the assistant can
`Read` it. Telegram compresses photos, so if you need the original file, send
it as a document instead (long-press → Send as File).
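
To confirm that a photo arrived, you can look for the newest file in the inbox.
This is a minimal sketch: `latest_inbox_file` is a hypothetical helper, and it
assumes downloads land directly in `inbox/` with no newlines in their names.

```sh
# Hypothetical helper: prints the most recently modified inbox entry.
# Assumption: flat directory, no newlines in file names.
latest_inbox_file() {
  inbox="${1:-$HOME/.claude/channels/telegram/inbox}"
  # ls -t sorts by modification time, newest first.
  name=$(ls -t "$inbox" 2>/dev/null | head -n 1)
  # Fail if the directory is missing or empty.
  [ -n "$name" ] || return 1
  printf '%s/%s\n' "$inbox" "$name"
}
```

Send the bot a photo, then run `latest_inbox_file` to see where it was saved.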

## No history or search

Telegram's Bot API exposes **neither** message history nor search. The bot
only sees messages as they arrive, so no `fetch_messages` tool exists. If the
assistant needs earlier context, it will ask you to paste or summarize.

For the same reason, there's no `download_attachment` tool for historical
messages. Photos are downloaded as soon as they arrive, because the bot can't
look up the message again later.
