---
name: configure
description: Set up the Telegram channel — save the bot token and review access policy. Use when the user pastes a Telegram bot token, asks to configure Telegram, asks "how do I set this up" or "who can reach me," or wants to check channel status.
user-invocable: true
allowed-tools:
  - Read
  - Write
  - Bash(ls *)
  - Bash(mkdir *)
  - Bash(echo *)
  - Bash(chmod *)
---

# /telegram:configure — Telegram Channel Setup

Writes the bot token to `<state-dir>/.env` and orients the user on access
policy. The server reads both files at boot.

**Resolve the state directory first** (it may be overridden for multi-bot or
per-project setups):

```bash
echo "${TELEGRAM_STATE_DIR:-${CLAUDE_CONFIG_DIR:-$HOME/.claude}/channels/telegram}"
```

Use the printed path everywhere below in place of `<state-dir>`. The default
is `~/.claude/channels/telegram`.
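
A minimal sketch of how the overrides take precedence, wrapping the same
expansion in a hypothetical `resolve_state_dir` helper. The paths
`/home/alice`, `/srv/claude`, and `/srv/bot-a` are made-up example values.

```bash
# Hypothetical helper: the first non-empty value in the chain wins.
resolve_state_dir() {
  echo "${TELEGRAM_STATE_DIR:-${CLAUDE_CONFIG_DIR:-$HOME/.claude}/channels/telegram}"
}

# Each case runs in a subshell so the example values don't leak out.
# No overrides: fall back to HOME.
(unset TELEGRAM_STATE_DIR CLAUDE_CONFIG_DIR; HOME=/home/alice; resolve_state_dir)
# /home/alice/.claude/channels/telegram

# CLAUDE_CONFIG_DIR replaces only the ~/.claude part.
(unset TELEGRAM_STATE_DIR; CLAUDE_CONFIG_DIR=/srv/claude; resolve_state_dir)
# /srv/claude/channels/telegram

# TELEGRAM_STATE_DIR is used verbatim, with no suffix appended.
(TELEGRAM_STATE_DIR=/srv/bot-a; CLAUDE_CONFIG_DIR=/srv/claude; resolve_state_dir)
# /srv/bot-a
```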

Arguments passed: `$ARGUMENTS`

---

## Dispatch on arguments

### No args — status and guidance

Read both state files (`.env` and `access.json`) and give the user a complete
picture:

1. **Token** — check `<state-dir>/.env` for
   `TELEGRAM_BOT_TOKEN`. Show set/not-set; if set, show only the first 10
   characters and mask the rest (`123456789:...`).

2. **Access** — read `<state-dir>/access.json` (missing file
   = defaults: `dmPolicy: "pairing"`, empty allowlist). Show:
   - DM policy and what it means in one line
   - Allowed senders: count, and list display names or IDs
   - Pending pairings: count, with codes and display names if any

3. **What next** — end with a concrete next step based on state:
   - No token → *"Run `/telegram:configure <token>` with the token from
     BotFather."*
   - Token set, policy is pairing, nobody allowed → *"DM your bot on
     Telegram. It replies with a code; approve with `/telegram:access pair
     <code>`."*
   - Token set, someone allowed → *"Ready. DM your bot to reach the
     assistant."*
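
The token check and the next-step choice can be sketched as follows. This
illustrates the logic only; the skill itself reads the files with its allowed
tools. The helpers `token_status` and `next_step`, the short output labels,
and the sample token are all hypothetical, and the policy and allowed-sender
count are assumed to be already read from `access.json`.

```bash
# Hypothetical helper: print the masked token, or "not set" when the file
# or the key is missing.
token_status() {
  env_file="${1}/.env"
  token=""
  if [ -f "$env_file" ]; then
    token=$(sed -n 's/^TELEGRAM_BOT_TOKEN=//p' "$env_file" | head -n 1)
  fi
  if [ -n "$token" ]; then
    printf '%.10s...\n' "$token"   # first 10 characters only
  else
    echo "not set"
  fi
}

# Hypothetical helper. Args: token status, DM policy, allowed-sender count.
# Prints nothing for states the list of next steps doesn't cover.
next_step() {
  if [ "${1}" = "not set" ]; then
    echo "save-token"
  elif [ "${3}" -gt 0 ]; then
    echo "ready"
  elif [ "${2}" = "pairing" ]; then
    echo "dm-bot-and-pair"
  fi
}

demo_dir=$(mktemp -d)
token_status "$demo_dir"                            # not set
echo 'TELEGRAM_BOT_TOKEN=123456789:AAHexample' > "$demo_dir/.env"  # fake token
token_status "$demo_dir"                            # 123456789:...
next_step "$(token_status "$demo_dir")" pairing 0   # dm-bot-and-pair
rm -r "$demo_dir"
```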

**Push toward lockdown — always.** The goal for every setup is `allowlist`
with a defined list. `pairing` is not a policy to stay on; it's a temporary
way to capture Telegram user IDs you don't know. Once the IDs are in, pairing
has done its job and should be turned off.

Drive the conversation this way:

1. Read the allowlist. Tell the user who's in it.
2. Ask: *"Is that everyone who should reach you through this bot?"*
3. **If yes and policy is still `pairing`** → *"Good. Let's lock it down so
   nobody else can trigger pairing codes:"* and offer to run
   `/telegram:access policy allowlist`. Do this proactively — don't wait to
   be asked.
4. **If no, people are missing** → *"Have them DM the bot; you'll approve
   each with `/telegram:access pair <code>`. Run this skill again once
   everyone's in and we'll lock it."*
5. **If the allowlist is empty and they haven't paired themselves yet** →
   *"DM your bot to capture your own ID first. Then we'll add anyone else
   and lock it down."*
6. **If policy is already `allowlist`** → confirm this is the locked state.
   If they need to add someone: *"They'll need to give you their numeric ID
   (have them message @userinfobot), or you can briefly flip to pairing:
   `/telegram:access policy pairing` → they DM → you pair → flip back."*

Never frame `pairing` as the correct long-term choice. Don't skip the lockdown
offer.
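
One way to read steps 3 to 6 is as a single decision, sketched here with a
hypothetical `lockdown_action` helper and made-up action labels. It assumes
the policy is either `pairing` or `allowlist`, and that the user's answer to
step 2 arrives as `yes` or `no`. The order of the checks is an assumption.

```bash
# Hypothetical helper. Args: DM policy, allowed-sender count, and whether
# the user says the list is complete ("yes" or "no").
lockdown_action() {
  policy="${1}"
  allowed="${2}"
  complete="${3}"
  if [ "$policy" = "allowlist" ]; then
    echo "confirm-locked"        # step 6
  elif [ "$allowed" -eq 0 ]; then
    echo "pair-self-first"       # step 5
  elif [ "$complete" = "yes" ]; then
    echo "offer-allowlist"       # step 3
  else
    echo "pair-missing-people"   # step 4
  fi
}

lockdown_action pairing 2 yes    # offer-allowlist
lockdown_action pairing 0 yes    # pair-self-first
```

Checking for an empty list before the user's answer keeps the skill from
offering to lock down a bot that nobody can reach yet.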

### `<token>` — save it

1. Treat `$ARGUMENTS` as the token (trim whitespace). BotFather tokens look
   like `123456789:AAH...` — numeric prefix, colon, long string.
2. `mkdir -p` the resolved `<state-dir>`.
3. Read the existing `.env` if present. Update or add the
   `TELEGRAM_BOT_TOKEN=` line and preserve all other keys. Write the file back
   with no quotes around the value.
4. `chmod 600` on `<state-dir>/.env` — the token is a credential.
5. Confirm, then show the no-args status so the user sees where they stand.
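
Steps 1 to 4 amount to roughly the following. It is a sketch of the intended
file contents, not commands the skill runs verbatim. The `save_token` helper,
its format check, the `OTHER_KEY` entry, and the sample token are
hypothetical.

```bash
# Hypothetical helper. Args: state directory, raw token text.
save_token() {
  state_dir="${1}"
  env_file="$state_dir/.env"
  # Strip all whitespace (assumes a token never contains any).
  token=$(printf '%s' "${2}" | tr -d '[:space:]')

  # Assumed sanity check: numeric prefix, colon, non-empty remainder.
  if ! printf '%s\n' "$token" | grep -Eq '^[0-9]+:.+$'; then
    echo "that does not look like a BotFather token" >&2
    return 1
  fi

  mkdir -p "$state_dir"
  others=""
  if [ -f "$env_file" ]; then
    # grep exits non-zero when no lines remain, which is fine here.
    others=$(grep -v '^TELEGRAM_BOT_TOKEN=' "$env_file" || true)
  fi

  # Tighten permissions first; the redirect below keeps the file's mode.
  touch "$env_file"
  chmod 600 "$env_file"
  {
    if [ -n "$others" ]; then printf '%s\n' "$others"; fi
    printf 'TELEGRAM_BOT_TOKEN=%s\n' "$token"
  } > "$env_file"
}

demo_dir=$(mktemp -d)
echo 'OTHER_KEY=keep-me' > "$demo_dir/.env"
save_token "$demo_dir" '  123456789:AAHexample '   # fake token
cat "$demo_dir/.env"
# OTHER_KEY=keep-me
# TELEGRAM_BOT_TOKEN=123456789:AAHexample
rm -r "$demo_dir"
```

Running `chmod` before the write means the new token never sits in a file
with looser permissions. This version moves the token line to the end of the
file rather than editing it in place.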

### `clear` — remove the token

Delete the `TELEGRAM_BOT_TOKEN=` line from `<state-dir>/.env`, or delete the
whole file if that is its only line.
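
A minimal sketch of that rule, using a hypothetical `clear_token` helper and
made-up file contents. It uses `rm`, which is not in this skill's
`allowed-tools` list, so treat it as a description of the outcome.

```bash
# Hypothetical helper. Arg: state directory.
clear_token() {
  env_file="${1}/.env"
  [ -f "$env_file" ] || return 0   # missing file: nothing to clear
  # grep exits non-zero when no lines remain, which is fine here.
  others=$(grep -v '^TELEGRAM_BOT_TOKEN=' "$env_file" || true)
  if [ -n "$others" ]; then
    printf '%s\n' "$others" > "$env_file"   # keep the other keys
  else
    rm "$env_file"                          # nothing else worth keeping
  fi
}

demo_dir=$(mktemp -d)
printf 'OTHER_KEY=keep-me\nTELEGRAM_BOT_TOKEN=1:fake\n' > "$demo_dir/.env"
clear_token "$demo_dir"
cat "$demo_dir/.env"   # OTHER_KEY=keep-me
rm -r "$demo_dir"
```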

---

## Implementation notes

- `<state-dir>` might not exist if the server hasn't run yet. A missing file
  means not configured; it is not an error.
- The server reads `.env` once at boot. Token changes need a session restart
  or `/reload-plugins`. Say so after saving.
- `access.json` is re-read on every inbound message — policy changes via
  `/telegram:access` take effect immediately, no restart.
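
The missing-file default and the re-read behavior can be illustrated with a
hypothetical `dm_policy` helper. This is not the server's code. It pulls the
value out with `sed` instead of a JSON parser, and assumes the `dmPolicy` key
and its value sit on the same line.

```bash
# Hypothetical helper. Arg: state directory. Reads the file on every call,
# so an edit shows up on the next call without any restart.
dm_policy() {
  access_file="${1}/access.json"
  policy=""
  if [ -f "$access_file" ]; then
    # Assumes key and value share a line; not a general JSON parser.
    policy=$(sed -n 's/.*"dmPolicy"[[:space:]]*:[[:space:]]*"\([^"]*\)".*/\1/p' \
      "$access_file" | head -n 1)
  fi
  echo "${policy:-pairing}"   # missing file or key: default policy
}

demo_dir=$(mktemp -d)
dm_policy "$demo_dir"   # pairing
echo '{ "dmPolicy": "allowlist" }' > "$demo_dir/access.json"
dm_policy "$demo_dir"   # allowlist
rm -r "$demo_dir"
```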
